# Cancellation
Source: https://modelcontextprotocol.io/specification/2026-07-28/basic/patterns/cancellation

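The Model Context Protocol (MCP) supports optional cancellation of in-progress requests
through notification messages. A client **SHOULD** send a cancellation notification
to indicate that a request it previously issued should be terminated. On Streamable HTTP,
closing the response stream serves this purpose instead (see
[Transport-Specific Cancellation](#transport-specific-cancellation)).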

When a server tears down a subscription stream, it **MUST** send
`notifications/cancelled` referencing the ID of the `subscriptions/listen` request for
that stream (see [Subscriptions][subscriptions]). Servers **MUST NOT** send
`notifications/cancelled` for any other purpose.
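
One way a server could satisfy both rules is to emit the notification from a single
place that only knows about `subscriptions/listen` request IDs. In this minimal sketch,
`SubscriptionRegistry`, its methods, the `send` callback, and the sample IDs are
hypothetical and not part of any SDK:

```python
import json


class SubscriptionRegistry:
    """Hypothetical server-side record of open `subscriptions/listen` streams."""

    def __init__(self, send):
        self._send = send  # Assumed callback: delivers one serialized message.
        self._open = set()  # IDs of `subscriptions/listen` requests still streaming.

    def opened(self, request_id):
        self._open.add(request_id)

    def tear_down(self, request_id, reason=None):
        """Notify the client if `request_id` is an open subscription."""
        if request_id not in self._open:
            return False  # Any other request ID must never be cancelled by the server.
        self._open.remove(request_id)
        params = {"requestId": request_id}
        if reason is not None:
            params["reason"] = reason
        self._send(json.dumps(
            {"jsonrpc": "2.0", "method": "notifications/cancelled", "params": params}
        ))
        return True


outbox = []
registry = SubscriptionRegistry(outbox.append)
registry.opened("sub-1")
registry.tear_down("sub-1", "Server shutting down")  # Sends one notification.
registry.tear_down("123")  # Not an open subscription, so nothing is sent.
```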

## Cancellation Flow

When a client wants to cancel an in-progress request, it sends a `notifications/cancelled`
notification containing:

* The ID of the request to cancel
* An optional reason string that can be logged or displayed

```json
{
  "jsonrpc": "2.0",
  "method": "notifications/cancelled",
  "params": {
    "requestId": "123",
    "reason": "User requested cancellation"
  }
}
```
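
A client might derive this message directly from the request it sent earlier, so that
`requestId` keeps the exact value and type of the original `id`. The helper
`cancellation_for` and the sample request (including the `slow_tool` name) in this
sketch are hypothetical:

```python
import json


def cancellation_for(request, reason=None):
    """Hypothetical helper: build the notification that cancels `request`."""
    # Copy the ID unchanged; the string "123" and the number 123 are different IDs.
    params = {"requestId": request["id"]}
    if reason is not None:
        params["reason"] = reason  # The reason is optional, so omit it when absent.
    # A JSON-RPC notification has no top-level "id" and receives no response.
    return {"jsonrpc": "2.0", "method": "notifications/cancelled", "params": params}


# Hypothetical request previously issued by the client.
request = {
    "jsonrpc": "2.0",
    "id": "123",
    "method": "tools/call",
    "params": {"name": "slow_tool"},
}
print(json.dumps(cancellation_for(request, "User requested cancellation"), indent=2))
```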

## Transport-Specific Cancellation

How a client signals cancellation depends on the transport:

* **Streamable HTTP**: Closing the Server-Sent Events (SSE) response stream is the
  cancellation signal. The server **MUST** treat a client disconnect as cancellation of
  that request. No `notifications/cancelled` message is required or expected.
* **stdio**: There is no per-request stream to close. The client **MUST** send a
  `notifications/cancelled` notification referencing the request ID.
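
A client could hide this difference behind a common `cancel` method. The classes in this
minimal sketch are hypothetical, `io.StringIO` stands in for the real pipe and HTTP
response stream, and stdio messages use newline-delimited JSON framing:

```python
import io
import json


class StreamableHttpClient:
    """Hypothetical client that tracks one response stream per request."""

    def __init__(self):
        self._streams = {}

    def track(self, request_id, stream):
        self._streams[request_id] = stream

    def cancel(self, request_id):
        stream = self._streams.pop(request_id, None)
        if stream is not None:
            stream.close()  # The disconnect is the signal; no message is sent.


class StdioClient:
    """Hypothetical client whose requests all share one pipe to the server."""

    def __init__(self, server_stdin):
        self._stdin = server_stdin

    def cancel(self, request_id):
        message = {
            "jsonrpc": "2.0",
            "method": "notifications/cancelled",
            "params": {"requestId": request_id},
        }
        # stdio framing: one JSON message per line. The pipe stays open.
        self._stdin.write(json.dumps(message) + "\n")
        self._stdin.flush()


response_stream = io.StringIO()  # Stand-in for an SSE response stream.
http_client = StreamableHttpClient()
http_client.track("123", response_stream)
http_client.cancel("123")

pipe = io.StringIO()  # Stand-in for the server's stdin.
StdioClient(pipe).cancel("123")
```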

## Timeouts

Implementations **SHOULD** establish timeouts for all sent requests to prevent hung
connections and resource exhaustion. When a request has not received a success or error
response within the timeout period, the sender **SHOULD** cancel the request and stop
waiting for a response. As described in
[Transport-Specific Cancellation](#transport-specific-cancellation), cancelling means:

* **Streamable HTTP**: closing the response stream for the request, which constitutes
  cancellation.
* **stdio**: sending a `notifications/cancelled` notification referencing the request ID.

SDKs and other middleware **SHOULD** allow these timeouts to be configured on a
per-request basis.
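
A per-request timeout can be sketched as a thin wrapper around the pending response.
Here `await_response`, the `cancel` callback (standing in for whichever transport signal
applies), and the 30-second default are assumptions made for illustration:

```python
import asyncio

DEFAULT_TIMEOUT = 30.0  # Hypothetical default, in seconds.


async def await_response(response, request_id, cancel, timeout=DEFAULT_TIMEOUT):
    """Hypothetical wrapper: wait for `response`, cancelling the request on timeout."""
    try:
        # wait_for stops waiting on `response` once the timeout elapses.
        return await asyncio.wait_for(response, timeout)
    except asyncio.TimeoutError:
        cancel(request_id)  # Assumed callback: close the stream or send the notification.
        raise


async def demo():
    cancelled = []
    never_answered = asyncio.get_running_loop().create_future()
    try:
        # The caller overrides the default timeout for this one request.
        await await_response(never_answered, "123", cancelled.append, timeout=0.01)
    except asyncio.TimeoutError:
        pass
    return cancelled


print(asyncio.run(demo()))  # ['123']
```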

Implementations **MAY** reset the timeout clock on receiving a
[progress notification](/specification/2026-07-28/basic/patterns/progress) corresponding to
the request, since it implies that work is still happening. However, implementations
**SHOULD** always enforce a maximum timeout, regardless of progress notifications, to
limit the impact of a misbehaving client or server.
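
One way to combine the two rules is to track a resettable deadline alongside a fixed
one and expire at whichever comes first. In this minimal sketch, `RequestDeadline` and
the timeout values are hypothetical, and times are passed in as seconds so the behavior
is easy to follow:

```python
class RequestDeadline:
    """Hypothetical timer with a resettable deadline and a fixed maximum."""

    def __init__(self, start, idle_timeout, max_timeout):
        self._idle_timeout = idle_timeout
        self._soft = start + idle_timeout  # Pushed back by progress notifications.
        self._hard = start + max_timeout  # Never moves.

    def on_progress(self, now):
        if not self.expired(now):  # Late progress does not revive an expired request.
            self._soft = now + self._idle_timeout

    def expired(self, now):
        return now >= min(self._soft, self._hard)


deadline = RequestDeadline(start=0, idle_timeout=10, max_timeout=25)
deadline.on_progress(8)  # The soft deadline moves from 10 to 18.
print(deadline.expired(15))  # False
deadline.on_progress(17)  # The soft deadline moves to 27, past the maximum of 25.
print(deadline.expired(25))  # True
```

In practice, a monotonic clock such as `time.monotonic()` would be a reasonable source
for `start` and `now`, since it is unaffected by system clock adjustments.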

## Behavior Requirements

1. Cancellation notifications **MUST** only reference requests that:
   * Were previously issued by the client
   * Are believed to still be in progress
2. Server-sent cancellation notifications **MUST** reference the
   `subscriptions/listen` request whose subscription stream is being terminated
3. Servers receiving cancellation notifications **SHOULD**:
   * Stop processing the cancelled request
   * Free associated resources
   * Not send a response for the cancelled request
4. Servers **MAY** ignore cancellation notifications if:
   * The referenced request is unknown
   * Processing has already completed
   * The request cannot be cancelled
5. The client **SHOULD** ignore any response to the cancelled request that arrives
   after the cancellation
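
Requirements 3 and 4 can be sketched by running each request as its own task. The
`InFlightRequests` class, the `send` callback, and the handlers are hypothetical, and
error responses are omitted for brevity:

```python
import asyncio


class InFlightRequests:
    """Hypothetical server-side table of running requests."""

    def __init__(self, send):
        self._send = send  # Assumed callback: delivers one message to the client.
        self._tasks = {}

    def start(self, request_id, handler):
        task = asyncio.create_task(self._run(request_id, handler))
        self._tasks[request_id] = task
        # Drop the entry whether the task completes or is cancelled.
        task.add_done_callback(lambda _: self._tasks.pop(request_id, None))
        return task

    async def _run(self, request_id, handler):
        result = await handler()  # Cancellation raises here, skipping the response.
        self._send({"jsonrpc": "2.0", "id": request_id, "result": result})

    def on_cancelled(self, params):
        task = self._tasks.get(params["requestId"])
        if task is not None:  # IDs not in the table are ignored.
            task.cancel()  # Has no effect if the task already finished.


async def demo():
    sent = []
    server = InFlightRequests(sent.append)
    slow = server.start("123", lambda: asyncio.sleep(60, result={}))
    await server.start("124", lambda: asyncio.sleep(0, result={}))
    server.on_cancelled({"requestId": "123"})  # Still running: stopped.
    server.on_cancelled({"requestId": "124"})  # Already completed: ignored.
    server.on_cancelled({"requestId": "999"})  # Unknown: ignored.
    await asyncio.gather(slow, return_exceptions=True)
    return [message["id"] for message in sent]


print(asyncio.run(demo()))  # ['124']
```

With this design, a handler can free its own resources in a `finally` block, which runs
when the task is cancelled mid-request.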

## Timing Considerations

Due to network latency, cancellation notifications may arrive after request processing
has completed, and potentially after a response has already been sent.

Both parties **MUST** handle these race conditions gracefully:

```mermaid
sequenceDiagram
   participant Client
   participant Server

   Client->>Server: Request (ID: 123)
   Note over Server: Processing starts
   Client--)Server: notifications/cancelled (ID: 123)
   alt If already completed
      Note over Server: Processing may have<br/>completed before<br/>cancellation arrives
   else If not completed
      Note over Server: Stop processing
   end
```
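
On the client side, both orderings of the race can be handled with one table of pending
requests: whichever event arrives first removes the entry, and the other becomes a
no-op. This is a single-threaded sketch in which `PendingRequests` and its callbacks are
hypothetical:

```python
class PendingRequests:
    """Hypothetical client-side table of requests awaiting a response."""

    def __init__(self, signal_cancel):
        self._signal_cancel = signal_cancel  # Assumed transport-specific callback.
        self._pending = {}

    def register(self, request_id, callback):
        self._pending[request_id] = callback

    def cancel(self, request_id):
        if self._pending.pop(request_id, None) is None:
            return False  # No longer pending, so there is nothing to cancel.
        self._signal_cancel(request_id)
        return True

    def on_response(self, message):
        callback = self._pending.pop(message["id"], None)
        if callback is None:
            return False  # No longer pending, so the late response is dropped.
        callback(message)
        return True


signals, results = [], []
client = PendingRequests(signals.append)
client.register("123", results.append)
client.register("124", results.append)

client.cancel("123")  # Cancellation happens first.
client.on_response({"jsonrpc": "2.0", "id": "123", "result": {}})  # Ignored.

client.on_response({"jsonrpc": "2.0", "id": "124", "result": {}})  # Response is first.
client.cancel("124")  # Nothing is signaled.
```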

## Implementation Notes

* Both parties **SHOULD** log cancellation reasons for debugging
* Application UIs **SHOULD** indicate when cancellation is requested

## Error Handling

Invalid cancellation notifications **SHOULD** be ignored. These include notifications
that:

* Reference an unknown request ID
* Reference a request that has already completed
* Are malformed

Ignoring them preserves the "fire and forget" nature of notifications while tolerating
the race conditions inherent in asynchronous communication.
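
A receiver might fold all three cases into one check that never raises and never
replies. In this sketch, `cancellation_target`, the `in_flight` set, and the logger name
are hypothetical, and request IDs are assumed to be strings or integers:

```python
import json
import logging

logger = logging.getLogger("example.cancellation")  # Hypothetical logger name.


def cancellation_target(raw, in_flight):
    """Hypothetical check: return the request ID to cancel, or None to ignore."""
    try:
        message = json.loads(raw)
    except json.JSONDecodeError:
        return None  # Malformed: not valid JSON.
    if not isinstance(message, dict):
        return None  # Malformed: not a JSON object.
    if message.get("method") != "notifications/cancelled":
        return None  # Not a cancellation notification.
    params = message.get("params")
    if not isinstance(params, dict):
        return None  # Malformed: params missing or not an object.
    request_id = params.get("requestId")
    # Assumed ID types: string or integer. bool is excluded as a subclass of int.
    if isinstance(request_id, bool) or not isinstance(request_id, (str, int)):
        return None
    if request_id not in in_flight:
        return None  # Unknown or already completed.
    logger.debug("Cancelling %r: %s", request_id, params.get("reason"))
    return request_id


raw = json.dumps({
    "jsonrpc": "2.0",
    "method": "notifications/cancelled",
    "params": {"requestId": "123"},
})
print(cancellation_target(raw, {"123"}))  # 123
print(cancellation_target(raw, set()))  # None
```

Callers would compare the result with `is not None`, because an ID such as `0` is falsy.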

[subscriptions]: /specification/2026-07-28/basic/patterns/subscriptions