# Overview
Source: https://modelcontextprotocol.io/specification/2026-07-28/basic/patterns/index

This page defines the message patterns of the core protocol: the ways a
client and server compose JSON-RPC
[requests, responses, and notifications](/specification/2026-07-28/basic/index#messages)
into interactions. Every
[transport](/specification/2026-07-28/basic/transports) carries all of these
patterns; transports differ only in how messages are framed and delivered.

Every interaction begins with the client:

* The **client** sends JSON-RPC *requests* and *notifications*.
* The **server** answers each request with a JSON-RPC *response* (a result
  or error), optionally preceded by *notifications* scoped to that request.

Servers **MUST NOT** initiate JSON-RPC requests, so clients have nothing to
answer and do not send JSON-RPC responses.
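
These direction rules can be sketched as a small check that classifies a
message by its JSON-RPC members and tests whether a given side may send it.
This is a minimal sketch: the helper names and the `example/method` method are
hypothetical, and it skips full JSON-RPC validation.

```python
from typing import Any

Message = dict[str, Any]

# Message kinds each side may send under the rules above.
ALLOWED_KINDS = {
    "client": {"request", "notification"},
    "server": {"response", "notification"},
}


def message_kind(message: Message) -> str:
    """Hypothetical helper: classify a message by the members it carries."""
    if "method" in message:
        # Requests carry an id; notifications do not.
        return "request" if "id" in message else "notification"
    if "result" in message or "error" in message:
        return "response"
    raise ValueError("not a JSON-RPC message")


def may_send(sender: str, message: Message) -> bool:
    """Hypothetical helper: return True if `sender` may send `message`."""
    return message_kind(message) in ALLOWED_KINDS[sender]


# "example/method" is a placeholder, not a method defined by the protocol.
request = {"jsonrpc": "2.0", "id": 1, "method": "example/method"}
print(may_send("client", request))  # True
print(may_send("server", request))  # False
```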

## Request and Response

The client sends a request; the server answers it with a result or an error.
While the request is in flight, the server **MAY** send notifications scoped
to it, such as
[`notifications/progress`](/specification/2026-07-28/basic/patterns/progress)
and [`notifications/message`](/specification/2026-07-28/server/utilities/logging).

```mermaid
sequenceDiagram
    participant Client
    participant Server

    Client->>Server: request
    Server-->>Client: notifications/progress (optional)
    Server-->>Client: response
```
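
From the client's side, the exchange above amounts to reading messages until
the response with the matching `id` arrives, handing off notifications along
the way. The following is a minimal sketch, assuming an in-memory generator
stands in for the server and transport. The function names and `example/method`
are hypothetical; the linked progress page defines the progress fields.

```python
from collections.abc import Callable, Iterable, Iterator
from typing import Any

Message = dict[str, Any]


def example_server(request: Message) -> Iterator[Message]:
    """Hypothetical server: two progress notifications, then the response."""
    token = request["params"]["_meta"]["progressToken"]
    for step in (1, 2):
        # Each progress notification carries the client's progress token.
        yield {
            "jsonrpc": "2.0",
            "method": "notifications/progress",
            "params": {"progressToken": token, "progress": step, "total": 2},
        }
    yield {
        "jsonrpc": "2.0",
        "id": request["id"],
        "result": {"resultType": "complete", "ok": True},
    }


def await_result(
    request_id: int,
    incoming: Iterable[Message],
    on_notification: Callable[[Message], None],
) -> Message:
    """Hypothetical helper: consume messages until the request is answered."""
    for message in incoming:
        if "method" in message:
            # Servers never send requests, so this is a notification.
            on_notification(message)
        elif message.get("id") == request_id:
            if "error" in message:
                raise RuntimeError(message["error"]["message"])
            return message["result"]
    raise ConnectionError("stream ended before the response arrived")


# "example/method" is a placeholder, not a method defined by the protocol.
request = {
    "jsonrpc": "2.0",
    "id": 1,
    "method": "example/method",
    "params": {"_meta": {"progressToken": "abc123"}},
}
notifications: list[Message] = []
result = await_result(request["id"], example_server(request), notifications.append)
print(len(notifications), result)  # 2 {'resultType': 'complete', 'ok': True}
```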

## Multi Round-Trip Requests

When a server needs client input (sampling, elicitation, or roots) to
complete a request, it answers with an
[`InputRequiredResult`](/specification/2026-07-28/basic/patterns/mrtr#inputrequiredresult)
and the client retries the request under a new `id`, sending the original
params together with the matching `inputResponses`. See
[Multi Round-Trip Requests](/specification/2026-07-28/basic/patterns/mrtr).

```mermaid
sequenceDiagram
    participant Client
    participant Server

    Client->>Server: request (id: 1)
    Server-->>Client: InputRequiredResult (inputRequests)
    Client->>Server: request (id: 2, original params + inputResponses)
    Server-->>Client: response
```
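
The retry loop in this diagram can be sketched as follows. `inputRequests` and
`inputResponses` are maps sharing the same keys, a `resultType` of
`"input_required"` marks an `InputRequiredResult`, and `inputResponses` travels
in `params`, together with `requestState` when the server provides it. The
linked page defines the full shape, and this sketch omits any other fields it
requires. The function names, `example/method`, and the `max_rounds` limit are
hypothetical.

```python
import itertools
from collections.abc import Callable
from typing import Any

Message = dict[str, Any]

_ids = itertools.count(1)  # every attempt is a new request with a fresh id


def call_with_input(
    send: Callable[[Message], Message],
    method: str,
    params: Message,
    fulfil: Callable[[Any], Any],
    max_rounds: int = 5,  # hypothetical guard against endless retries
) -> Message:
    """Hypothetical helper: retry until the server stops asking for input."""
    current = dict(params)
    for _ in range(max_rounds):
        request = {
            "jsonrpc": "2.0",
            "id": next(_ids),
            "method": method,
            "params": current,
        }
        response = send(request)
        if "error" in response:
            raise RuntimeError(response["error"]["message"])
        result = response["result"]
        # resultType "input_required" means input is required.
        if result.get("resultType") != "input_required":
            return result
        # Each response is keyed like the request it answers.
        input_requests = result.get("inputRequests", {})
        answers = {key: fulfil(item) for key, item in input_requests.items()}
        current = {**params, "inputResponses": answers}
        if "requestState" in result:
            current["requestState"] = result["requestState"]  # opaque to the client
    raise RuntimeError("server still required input after max_rounds attempts")


sent: list[Message] = []


def example_server(request: Message) -> Message:
    """Hypothetical server that needs one answer before it can finish."""
    sent.append(request)
    answers = request["params"].get("inputResponses")
    if answers is None:
        result = {
            "resultType": "input_required",
            "inputRequests": {
                "name": {
                    "method": "elicitation/create",
                    "params": {
                        "mode": "form",
                        "message": "Who is asking?",
                        "requestedSchema": {
                            "type": "object",
                            "properties": {"name": {"type": "string"}},
                            "required": ["name"],
                        },
                    },
                }
            },
        }
    else:
        name = answers["name"]["content"]["name"]
        result = {"resultType": "complete", "greeting": f"Hello, {name}"}
    return {"jsonrpc": "2.0", "id": request["id"], "result": result}


answer = {"action": "accept", "content": {"name": "Ada"}}
final = call_with_input(example_server, "example/method", {"x": 1}, lambda _: answer)
print(final, [r["id"] for r in sent])
# {'resultType': 'complete', 'greeting': 'Hello, Ada'} [1, 2]
```

The server only ever answers; its need for input arrives as a result, which
keeps the client as the sole initiator of requests.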

## Subscribe and Notify

To receive change notifications (list changes, resource updates), the client
sends a
[`subscriptions/listen`](/specification/2026-07-28/basic/patterns/subscriptions)
request; the reply is a long-lived stream of the requested notification
types. Stream state is scoped to the request: if the underlying channel is
lost, the client re-issues the request.

```mermaid
sequenceDiagram
    participant Client
    participant Server

    Client->>Server: subscriptions/listen
    Server-->>Client: notifications/subscriptions/acknowledged
    note over Client,Server: Stream stays open
    Server-->>Client: notifications/* (tagged with subscriptionId)
```
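
A client that re-issues the request after losing the channel might look like
the minimal sketch below. It assumes a lost channel surfaces as a
`ConnectionError`; a response finishes the request. The function names,
`notifications/example`, the empty `params`, and the `max_attempts` limit are
hypothetical; the linked subscriptions page defines the full fields.

```python
import itertools
from collections.abc import Callable, Iterable, Iterator
from typing import Any

Message = dict[str, Any]

ACKNOWLEDGED = "notifications/subscriptions/acknowledged"
SUBSCRIPTION_ID = "io.modelcontextprotocol/subscriptionId"
_ids = itertools.count(1)


def listen(
    open_stream: Callable[[Message], Iterable[Message]],
    params: Message,
    max_attempts: int = 3,  # hypothetical retry limit
) -> Iterator[Message]:
    """Hypothetical helper: yield notifications, re-issuing on channel loss."""
    for _ in range(max_attempts):
        request = {
            "jsonrpc": "2.0",
            "id": next(_ids),
            "method": "subscriptions/listen",
            "params": params,
        }
        try:
            for message in open_stream(request):
                if "method" not in message:
                    return  # a response finishes the request
                if message["method"] != ACKNOWLEDGED:
                    yield message
        except ConnectionError:
            continue  # channel lost: send a new subscriptions/listen request
    raise ConnectionError("channel lost on every attempt")


attempts: list[int] = []


def flaky_channel(request: Message) -> Iterator[Message]:
    """Hypothetical channel that drops during the first attempt only."""
    attempts.append(request["id"])
    # The subscription ID travels in _meta; its value is the request's id.
    meta = {SUBSCRIPTION_ID: request["id"]}
    yield {"jsonrpc": "2.0", "method": ACKNOWLEDGED, "params": {"_meta": meta}}
    yield {
        "jsonrpc": "2.0",
        "method": "notifications/example",
        "params": {"_meta": meta},
    }
    if len(attempts) == 1:
        raise ConnectionError("channel lost")
    yield {
        "jsonrpc": "2.0",
        "id": request["id"],
        "result": {"resultType": "complete", "_meta": meta},
    }


received = list(listen(flaky_channel, {}))
print(attempts, len(received))  # [1, 2] 2
```

The sketch carries nothing from one attempt to the next, mirroring the rule
that stream state is scoped to the request.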

## Adding Patterns

All core protocol features are built from these patterns. A protocol
revision that adds a pattern defines it on this page. Transports carry new
patterns without changes, because patterns are expressed entirely in terms
of requests, responses, and notifications.
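
To illustrate this separation, the sketch below passes the same messages
through two framings, newline-delimited and length-prefixed. The
newline-delimited framing is the one the stdio transport uses; the
length-prefixed framing, the function names, and the `example/...` methods are
hypothetical illustrations. Neither framing inspects `method` or
`id`, so a new pattern would pass through either one unchanged.

```python
import json
import struct
from typing import Any

Message = dict[str, Any]


def encode_lines(messages: list[Message]) -> bytes:
    """stdio framing: one JSON message per line."""
    return b"".join(json.dumps(m).encode("utf-8") + b"\n" for m in messages)


def decode_lines(data: bytes) -> list[Message]:
    return [json.loads(line) for line in data.splitlines()]


def encode_prefixed(messages: list[Message]) -> bytes:
    """Hypothetical framing: a 4-byte big-endian length before each message."""
    frames = []
    for message in messages:
        payload = json.dumps(message).encode("utf-8")
        frames.append(struct.pack(">I", len(payload)) + payload)
    return b"".join(frames)


def decode_prefixed(data: bytes) -> list[Message]:
    messages, offset = [], 0
    while offset < len(data):
        (length,) = struct.unpack_from(">I", data, offset)
        offset += 4  # skip the length prefix
        messages.append(json.loads(data[offset:offset + length]))
        offset += length
    return messages


# A placeholder exchange built from a request, a notification, and a response.
exchange = [
    {"jsonrpc": "2.0", "id": 1, "method": "example/newPattern"},
    {"jsonrpc": "2.0", "method": "example/update"},
    {"jsonrpc": "2.0", "id": 1, "result": {"resultType": "complete"}},
]
print(decode_lines(encode_lines(exchange)) == exchange)  # True
print(decode_prefixed(encode_prefixed(exchange)) == exchange)  # True
```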