# Multi Round-Trip Requests
Source: https://modelcontextprotocol.io/specification/2026-07-28/basic/patterns/mrtr

> [!NOTE]
>
> Multi Round-Trip Requests (MRTR) was introduced in this version of the MCP
> specification. This replaces the previous approach of sending server-initiated
> requests. Servers **MUST** send server-to-client requests (such as
> `roots/list`, `sampling/createMessage`, or `elicitation/create`) using the
> MRTR pattern. The previous pattern of server-initiated requests is no longer
> supported. This is a breaking change.

> [!NOTE]
>
> For brevity, the request examples on this page omit the `_meta` request
> metadata (`io.modelcontextprotocol/protocolVersion`,
> `io.modelcontextprotocol/clientInfo`, and
> `io.modelcontextprotocol/clientCapabilities`). Every request **MUST** include
> the required `_meta` fields; see
> [`_meta`](/specification/2026-07-28/basic/index#_meta).

## Multi Round-Trip Requests

The Model Context Protocol (MCP) defines several server-to-client requests (such as
`roots/list`, `sampling/createMessage`, or `elicitation/create`) that let a server ask for additional
information while processing a client request. The **multi round-trip requests** pattern
provides a standardized way to handle these server-to-client requests without requiring a shared storage layer across
server instances or stateful load balancing.

The high-level flow works as follows:

1. The client sends an initial request to the server with the parameters needed to perform the operation.
2. The server determines that it needs additional information to fulfill the request and responds by asking for it.
3. The client gathers the requested information from the user or other sources, then retries the original request with that information included.
4. The server determines that it has enough information to complete the operation and responds with the final result.

```mermaid
sequenceDiagram
    participant C as Client
    participant S as Server
    C->>S: client request (id: 1, request params)
    note over S: Server needs more info <br/> to process request.
    S-->>C: Request for additional input.

    note over C: Client gathers input and <br/> retries initial request.
    C->>S: client request (id: 2, request params, requested input)
    note over S: Server has enough information <br/> to complete the request.
    S-->>C: Result (id: 2, result)
```
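The four steps can be sketched as a client-side retry loop against an in-process server. This is a minimal illustration of the control flow only: the function names, the `greet` tool, the `user_name` key, and the `max_rounds` limit are hypothetical simplifications.

```python
from itertools import count


def server(request: dict) -> dict:
    """Hypothetical server that keeps no state between calls."""
    answers = request["params"].get("inputResponses", {})
    if "user_name" not in answers:
        # Step 2: respond with a map of what is still needed.
        ask = {
            "method": "elicitation/create",
            "params": {
                "mode": "form",
                "message": "Please provide your name",
                "requestedSchema": {
                    "type": "object",
                    "properties": {"name": {"type": "string"}},
                    "required": ["name"],
                },
            },
        }
        result = {"resultType": "input_required", "inputRequests": {"user_name": ask}}
        return {"jsonrpc": "2.0", "id": request["id"], "result": result}
    # Step 4: enough information is present, so return the final result.
    text = f"Hello, {answers['user_name']['content']['name']}!"
    result = {"resultType": "complete", "content": [{"type": "text", "text": text}]}
    return {"jsonrpc": "2.0", "id": request["id"], "result": result}


def call(params: dict, gather, max_rounds: int = 5) -> dict:
    """Send a request, retrying with gathered input until it completes."""
    ids = count(1)
    base = {"jsonrpc": "2.0", "method": "tools/call"}
    request = {**base, "id": next(ids), "params": dict(params)}  # Step 1
    for _ in range(max_rounds):
        response = server(request)
        result = response["result"]
        if result["resultType"] != "input_required":
            return response
        # Step 3: gather the input, then retry under a new id.
        answers = {key: gather(req) for key, req in result.get("inputRequests", {}).items()}
        retry_params = {**params, "inputResponses": answers}
        if "requestState" in result:
            retry_params["requestState"] = result["requestState"]
        request = {**base, "id": next(ids), "params": retry_params}
    raise RuntimeError("server kept asking for input")


print(call({"name": "greet"}, lambda req: {"action": "accept", "content": {"name": "octocat"}}))
# {'jsonrpc': '2.0', 'id': 2, 'result': {'resultType': 'complete', 'content': [{'type': 'text', 'text': 'Hello, octocat!'}]}}
```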

### Core Types

MCP implements this flow using the following types.

#### InputRequests

An [`InputRequests`](/specification/2026-07-28/schema#inputrequests) object is a map of server-to-client requests.
Keys are server-assigned string identifiers;
values are request objects (e.g., [`ElicitRequest`](/specification/2026-07-28/schema#elicitrequest), [`CreateMessageRequest`](/specification/2026-07-28/schema#createmessagerequest), or [`ListRootsRequest`](/specification/2026-07-28/schema#listrootsrequest)).

```json
{
  "github_login": {
    "method": "elicitation/create",
    "params": {
      "mode": "form",
      "message": "Please provide your GitHub username",
      "requestedSchema": {
        "type": "object",
        "properties": {
          "name": { "type": "string" }
        },
        "required": ["name"]
      }
    }
  },
  "capital_of_france": {
    "method": "sampling/createMessage",
    "params": {
      "messages": [
        {
          "role": "user",
          "content": {
            "type": "text",
            "text": "What is the capital of France?"
          }
        }
      ],
      "systemPrompt": "You are a helpful assistant.",
      "maxTokens": 100
    }
  }
}
```

#### InputResponses

An [`InputResponses`](/specification/2026-07-28/schema#inputresponses) object is a map of the client's responses to the server's requests.
Keys correspond to the keys in the `InputRequests` map; values are the client's result for each request (e.g., [`ElicitResult`](/specification/2026-07-28/schema#elicitresult), [`CreateMessageResult`](/specification/2026-07-28/schema#createmessageresult), or [`ListRootsResult`](/specification/2026-07-28/schema#listrootsresult)).

```json
{
  "github_login": {
    "action": "accept",
    "content": {
      "name": "octocat"
    }
  },
  "capital_of_france": {
    "role": "assistant",
    "content": {
      "type": "text",
      "text": "The capital of France is Paris."
    },
    "model": "claude-3-sonnet-20240307",
    "stopReason": "endTurn"
  }
}
```
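One way a client might produce an `InputResponses` map is to dispatch each `InputRequests` entry on its `method` and store the result under the same key. In this sketch, `fulfill` and the handler table are hypothetical, the request `params` are trimmed, and the handlers return canned values in place of a real user prompt or model call.

```python
def fulfill(input_requests: dict, handlers: dict) -> dict:
    """Hypothetical helper: build InputResponses keyed like InputRequests."""
    return {
        key: handlers[request["method"]](request.get("params", {}))
        for key, request in input_requests.items()
    }


# Stub handlers (assumed); a real client would prompt the user or call a model.
handlers = {
    "elicitation/create": lambda params: {
        "action": "accept",
        "content": {"name": "octocat"},
    },
    "sampling/createMessage": lambda params: {
        "role": "assistant",
        "content": {"type": "text", "text": "The capital of France is Paris."},
        "model": "claude-3-sonnet-20240307",
        "stopReason": "endTurn",
    },
}

# Params are trimmed for brevity.
input_requests = {
    "github_login": {"method": "elicitation/create", "params": {"mode": "form"}},
    "capital_of_france": {
        "method": "sampling/createMessage",
        "params": {"maxTokens": 100},
    },
}

input_responses = fulfill(input_requests, handlers)
print(list(input_responses))  # ['github_login', 'capital_of_france']
```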

#### InputRequiredResult

An [`InputRequiredResult`](/specification/2026-07-28/schema#inputrequiredresult) is a type of [`Result`](/specification/2026-07-28/basic#responses)
indicating that additional input is needed before the request can be completed. It has a `resultType` of `"input_required"` and carries the following fields:

* `inputRequests` *(optional)*: An [`InputRequests`](/specification/2026-07-28/schema#inputrequests) map of server-to-client requests that the client must fulfill before retrying.
* `requestState` *(optional)*: An opaque string meaningful only to the server. Clients **MUST NOT** inspect, parse, modify, or make any assumptions about its contents.

```jsonc
{
  "jsonrpc": "2.0",
  "id": 1,
  "result": {
    "resultType": "input_required",
    "inputRequests": {
      // Elicitation request.
      "github_login": {
        "method": "elicitation/create",
        "params": {
          "mode": "form",
          "message": "Please provide your GitHub username",
          "requestedSchema": {
            "type": "object",
            "properties": {
              "name": { "type": "string" }
            },
            "required": ["name"]
          }
        }
      },
      // Sampling request.
      "capital_of_france": {
        "method": "sampling/createMessage",
        "params": {
          "messages": [
            {
              "role": "user",
              "content": {
                "type": "text",
                "text": "What is the capital of France?"
              }
            }
          ],
          "modelPreferences": {
            "hints": [{ "name": "claude-3-sonnet" }],
            "intelligencePriority": 0.8,
            "speedPriority": 0.5
          },
          "systemPrompt": "You are a helpful assistant.",
          "maxTokens": 100
        }
      }
    },
    "requestState": "AEAD-protected blob"
  }
}
```
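A client has to tell an `InputRequiredResult` apart from other responses before deciding whether to retry. The sketch below does this by checking `resultType`; the `PendingInput` and `as_input_required` names are hypothetical, and both optional fields are represented as `None` when absent.

```python
import json
from dataclasses import dataclass
from typing import Optional


@dataclass(frozen=True)
class PendingInput:
    """Hypothetical container for the two optional fields."""

    input_requests: Optional[dict]
    request_state: Optional[str]  # stored verbatim, never parsed


def as_input_required(response: dict) -> Optional[PendingInput]:
    """Return the pending input, or None for any other kind of response."""
    result = response.get("result", {})
    if result.get("resultType") != "input_required":
        return None
    return PendingInput(result.get("inputRequests"), result.get("requestState"))


raw = """{"jsonrpc": "2.0", "id": 1, "result": {
    "resultType": "input_required", "requestState": "AEAD-protected blob"}}"""
pending = as_input_required(json.loads(raw))
print(pending.request_state)  # AEAD-protected blob
```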

### Supported Requests

Servers **MAY** send `InputRequiredResult` responses on the following client requests:

| Client Request | Supports InputRequiredResult |
| - | - |
| [`prompts/get`](/specification/2026-07-28/server/prompts#getting-a-prompt) | Yes |
| [`resources/read`](/specification/2026-07-28/server/resources#reading-resources) | Yes |
| [`tools/call`](/specification/2026-07-28/server/tools#calling-tools) | Yes |

Servers **MUST NOT** send `InputRequiredResult` responses on any other client requests.
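A server could enforce this restriction with an allowlist checked just before a response is sent. The method names come from the table; `MRTR_METHODS` and `check_outgoing` are hypothetical names used for illustration.

```python
# Client requests on which an InputRequiredResult is allowed.
MRTR_METHODS = frozenset({"prompts/get", "resources/read", "tools/call"})


def check_outgoing(method: str, result: dict) -> dict:
    """Hypothetical guard: reject InputRequiredResult on unsupported methods."""
    if result.get("resultType") == "input_required" and method not in MRTR_METHODS:
        raise ValueError(f"InputRequiredResult is not allowed for {method}")
    return result


allowed = check_outgoing(
    "tools/call", {"resultType": "input_required", "requestState": "abc"}
)
```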

### Basic Workflow

The basic workflow describes how a server can request additional input from the client while handling a client request.
This example uses `tools/call` as the client request, but the same pattern applies to any of the supported requests listed above.

Notably, this workflow allows servers to request additional information without maintaining any server-side state.
The server encodes any needed context into the `requestState` field, which the client echoes back on retry.

```mermaid
sequenceDiagram
    participant U as User
    participant C as Client
    participant S as Server
    C->>S: tools/call (id: 1)
    note over S: Server needs more info via Elicitation
    S-->>C: InputRequiredResult (id: 1, ElicitRequest, requestState)
    note over C,S: Initial Request Terminated

    C->>U: Prompts user for input
    U-->>C: Provides responses

    note over C: Client retries tool call <br/> with inputResponses and requestState
    C->>S: tools/call (id: 2, ElicitResult, requestState)
    note over S: Server reconstitutes state<br/>Completes execution
    S-->>C: Result (id: 2, CallToolResult)
```

The initial request and the retry are completely independent: the server processing the retry does not need any information beyond
what is directly present in the retry request.
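To make that independence concrete, the sketch below implements a tool handler as a pure function that collects two values over successive rounds and carries earlier answers in `requestState`. The `join_team` tool, its fields, and the helper names are hypothetical, and `inputResponses` and `requestState` travel in the retry's `params`. The state is plain base64-encoded JSON with no integrity protection, which keeps the example short but would not suit state that affects authorization or business logic.

```python
import base64
import json

FIELDS = ["username", "team"]  # hypothetical inputs the tool needs


def encode_state(state: dict) -> str:
    # Unprotected encoding, for illustration only.
    return base64.urlsafe_b64encode(json.dumps(state).encode()).decode()


def decode_state(blob: str) -> dict:
    return json.loads(base64.urlsafe_b64decode(blob))


def elicit(field: str) -> dict:
    """Build a form elicitation request for a single string field."""
    schema = {
        "type": "object",
        "properties": {field: {"type": "string"}},
        "required": [field],
    }
    return {
        "method": "elicitation/create",
        "params": {
            "mode": "form",
            "message": f"Please provide your {field}",
            "requestedSchema": schema,
        },
    }


def handle_tool_call(params: dict) -> dict:
    """Depends only on params, so any server instance can handle any round."""
    # requestState and inputResponses arrive inside params.
    known = decode_state(params["requestState"]) if "requestState" in params else {}
    for key, response in params.get("inputResponses", {}).items():
        if key in FIELDS and response.get("action") == "accept":
            known[key] = response["content"][key]
    for field in FIELDS:
        if field not in known:
            return {
                "resultType": "input_required",
                "inputRequests": {field: elicit(field)},
                "requestState": encode_state(known),
            }
    text = f"{known['username']} joined {known['team']}"
    return {"resultType": "complete", "content": [{"type": "text", "text": text}]}


def retry(previous: dict, field: str, value: str) -> dict:
    """Client side: answer one field and echo requestState unchanged."""
    return {
        "name": "join_team",
        "inputResponses": {field: {"action": "accept", "content": {field: value}}},
        "requestState": previous["requestState"],
    }


first = handle_tool_call({"name": "join_team"})
second = handle_tool_call(retry(first, "username", "octocat"))
final = handle_tool_call(retry(second, "team", "docs"))
print(final["content"][0]["text"])  # octocat joined docs
```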

#### Server Requirements (Basic Workflow)

1. Servers **MAY** respond to any [supported client request](#supported-requests) with an `InputRequiredResult`.

2. The `InputRequiredResult` **MAY** include an `inputRequests` field.
   * `inputRequests` keys are server-assigned identifiers and **MUST** be unique within the scope of the request.
   * `inputRequests` values are request objects that **MUST** be one of [`ElicitRequest`](/specification/2026-07-28/schema#elicitrequest), [`CreateMessageRequest`](/specification/2026-07-28/schema#createmessagerequest), or [`ListRootsRequest`](/specification/2026-07-28/schema#listrootsrequest).

3. The `InputRequiredResult` **MAY** include a `requestState` field. If specified, this field is an opaque string meaningful only to the server. Servers are free to encode the state in any format (e.g., base64-encoded JSON, an encrypted JWT, or serialized binary).

4. If a client request contains a `requestState` field, servers **MUST** treat it as attacker-controlled input. If `requestState` influences authorization, resource access, or business logic, servers **MUST** protect its integrity (e.g., with HMAC or AEAD)
   and **MUST** reject state that fails verification. Integrity protection **MAY** be omitted only when tampering can cause nothing worse than request failure.

5. To prevent replay, servers **SHOULD** include the following inside the integrity-protected `requestState` payload and verify each on receipt:
   * the authenticated principal, rejecting state presented by a different principal;
   * a short expiry (TTL), rejecting state presented after it lapses;
   * an identifier for the originating request (e.g., the method name and a digest of its salient parameters), rejecting state presented on a request that does not match.
     > [!WARNING]
     >
     > Note that these measures bound the replay window and prevent cross-user
     > and cross-request reuse, but do not by themselves guarantee single-use.
     > Servers for which a given `requestState` must be consumed at most once
     > (e.g., one-time redemptions) **MUST** enforce that invariant server-side.

6. Servers **MUST** include at least one of `inputRequests` or `requestState` in every `InputRequiredResult` response.

7. Servers **MUST NOT** include in `inputRequests` any request type that the client has not declared support for in its capabilities. For example, if a client does not declare support for `elicitation`, the server **MUST NOT** include any `elicitation/create` requests in the `inputRequests` field.

8. Servers **MUST NOT** assume that clients will fulfill the `inputRequests` or retry the original request. Servers **MAY** return an `InputRequiredResult` on multiple attempts at the same request, prompting the user repeatedly until they have the information needed to complete it.
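Requirements 2, 6, and 7 can be checked in one place when the server constructs its response. In this sketch, `build_input_required` is a hypothetical helper; the `elicitation` capability name comes from requirement 7, while the `sampling` and `roots` entries are assumed, and only top-level capability keys are checked.

```python
from typing import Optional

# Allowed request methods and the client capability each one needs.
# The "sampling" and "roots" capability names are assumptions.
REQUIRED_CAPABILITY = {
    "elicitation/create": "elicitation",
    "sampling/createMessage": "sampling",
    "roots/list": "roots",
}


def build_input_required(
    client_capabilities: dict,
    input_requests: Optional[dict] = None,
    request_state: Optional[str] = None,
) -> dict:
    """Hypothetical builder for the result portion of the response."""
    if not input_requests and request_state is None:
        # Requirement 6 (an empty map is treated as absent here).
        raise ValueError("need inputRequests or requestState")

    result = {"resultType": "input_required"}
    if input_requests:
        for key, request in input_requests.items():
            capability = REQUIRED_CAPABILITY.get(request["method"])
            if capability is None:  # Requirement 2
                raise ValueError(f"{key}: unsupported request type")
            if capability not in client_capabilities:  # Requirement 7
                raise ValueError(f"{key}: client lacks {capability}")
        result["inputRequests"] = input_requests
    if request_state is not None:
        result["requestState"] = request_state
    return result


built = build_input_required({"roots": {}}, {"workspace": {"method": "roots/list"}})
```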

#### Client Requirements (Basic Workflow)

1. If a client receives an `InputRequiredResult` that contains the `inputRequests` field, the client **MUST** construct the requested
   inputs before retrying the original request. If the `InputRequiredResult` does *not* contain the `inputRequests` field,
   the client **MAY** retry the original request immediately.
2. If an `InputRequiredResult` contains the `requestState` field, the client **MUST** echo back the exact value of that field when retrying the original request.
   Clients **MUST NOT** inspect, parse, modify, or make any assumptions about the `requestState` contents. If the `InputRequiredResult` does not contain a `requestState` field, the client **MUST NOT** include one in the retry.
3. The JSON-RPC `id` **MUST** differ between the initial request and the retry, as they are independent requests.
4. Both the `inputRequests` and `requestState` fields affect only the client's retry of the original request. They **MUST NOT** be used for any other request that the client may be sending in parallel.
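These client requirements can be sketched as a function that derives the retry from the original request and the `InputRequiredResult`. The `build_retry` and `gather` names and the `whoami` tool are hypothetical, and the placement of `inputResponses` and `requestState` inside `params` is an assumption.

```python
import copy

# Assumed to live in params alongside the original request parameters.
MRTR_FIELDS = ("inputResponses", "requestState")


def build_retry(original: dict, result: dict, new_id, gather) -> dict:
    """Hypothetical helper: build the retry for one specific request."""
    if new_id == original["id"]:
        raise ValueError("the retry needs a different id")  # Requirement 3

    # Copy the params and drop fields left over from an earlier round, so the
    # original is untouched and no stale requestState is resent.
    params = {
        key: copy.deepcopy(value)
        for key, value in original.get("params", {}).items()
        if key not in MRTR_FIELDS
    }
    if "inputRequests" in result:  # Requirement 1
        params["inputResponses"] = {
            key: gather(request) for key, request in result["inputRequests"].items()
        }
    if "requestState" in result:  # Requirement 2: echo the exact value
        params["requestState"] = result["requestState"]

    return {
        "jsonrpc": "2.0",
        "id": new_id,
        "method": original["method"],
        "params": params,
    }


original = {
    "jsonrpc": "2.0",
    "id": 1,
    "method": "tools/call",
    "params": {"name": "whoami"},
}
result = {
    "resultType": "input_required",
    "inputRequests": {"github_login": {"method": "elicitation/create"}},
    "requestState": "AEAD-protected blob",
}
answer = {"action": "accept", "content": {"name": "octocat"}}
retry = build_retry(original, result, 2, lambda request: answer)
```

Because the function takes a single original request and returns a fresh object, the two fields stay scoped to that request's retry, in line with requirement 4.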

### Error Handling

Servers **SHOULD** validate that the data provided by the client is a valid `InputResponses` object and that its contents can be parsed correctly.
For protocol errors (malformed JSON, invalid schema, internal server errors), servers **SHOULD** return a JSON-RPC error response with an appropriate error code and message.

If additional, unexpected parameters are provided in the `InputResponses` object, the server **SHOULD** ignore any information it does not recognize or need.

If the client fails to send all the information requested in a previous `InputRequests` map, and the missing information is necessary for the server to process the request,
the server **SHOULD** respond with a new `InputRequiredResult` requesting the missing information again, rather than returning an error.
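The three cases (malformed input, unexpected entries, and missing entries) lead to three different outcomes, sketched below. The `triage_input` helper is hypothetical, its shape check is deliberately shallow, and the choice of the standard JSON-RPC `-32602` (Invalid params) code is an assumption about what counts as an appropriate error code.

```python
INVALID_PARAMS = -32602  # standard JSON-RPC code; its use here is an assumption


def triage_input(request_id, input_responses, needed: dict):
    """Return (early_response, usable_input); early_response is None if complete."""
    error = {
        "jsonrpc": "2.0",
        "id": request_id,
        "error": {"code": INVALID_PARAMS, "message": "Invalid InputResponses"},
    }
    if not isinstance(input_responses, dict):
        return error, {}

    # Keep only the keys the server asked for; anything else is ignored.
    usable = {key: input_responses[key] for key in needed if key in input_responses}
    if not all(isinstance(value, dict) for value in usable.values()):
        return error, {}

    # Missing input is not an error: ask again for just those entries.
    missing = {key: request for key, request in needed.items() if key not in usable}
    if missing:
        result = {"resultType": "input_required", "inputRequests": missing}
        return {"jsonrpc": "2.0", "id": request_id, "result": result}, usable
    return None, usable


needed = {
    "github_login": {"method": "elicitation/create"},
    "capital_of_france": {"method": "sampling/createMessage"},
}
early, usable = triage_input(2, {"github_login": {"action": "accept"}, "x": 1}, needed)
print(list(early["result"]["inputRequests"]))  # ['capital_of_france']
```

A server that re-requests only the missing entries would likely save `usable` in `requestState` so the earlier answers survive the next round.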

### Security Considerations

Because `requestState` passes through the client, malicious or compromised clients could attempt to modify it to alter server behavior,
bypass authorization checks, or corrupt server logic. Servers **MUST** validate `requestState` as described in the [server requirements](#server-requirements-basic-workflow) above.
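As a minimal sketch of server requirements 4 and 5, the code below protects `requestState` with HMAC-SHA256 and binds it to a principal, an expiry, and a digest of the originating request. The token layout, payload keys, function names, 300-second TTL, and hard-coded key are all assumptions for illustration; the specification leaves the format to the server.

```python
import base64
import hashlib
import hmac
import json
import time

# Placeholder key; a real deployment would load a secret shared by all instances.
SECRET = b"example-only-key"


def request_digest(method: str, arguments: dict) -> str:
    """Identify the originating request by method and salient parameters."""
    canonical = json.dumps([method, arguments], sort_keys=True, separators=(",", ":"))
    return hashlib.sha256(canonical.encode()).hexdigest()


def mac(body: str) -> str:
    return hmac.new(SECRET, body.encode(), hashlib.sha256).hexdigest()


def seal(state, principal, method, arguments, ttl=300, now=None) -> str:
    """Encode state as "<base64 payload>.<hex MAC>" (assumed layout)."""
    now = time.time() if now is None else now
    payload = {
        "sub": principal,
        "exp": now + ttl,
        "req": request_digest(method, arguments),
        "state": state,
    }
    body = base64.urlsafe_b64encode(json.dumps(payload).encode()).decode()
    return f"{body}.{mac(body)}"


def unseal(blob, principal, method, arguments, now=None):
    """Verify the token and return the state, or raise ValueError."""
    now = time.time() if now is None else now
    body, _, tag = blob.rpartition(".")
    # Check the MAC in constant time before parsing any client-supplied bytes.
    if not hmac.compare_digest(tag.encode(), mac(body).encode()):
        raise ValueError("integrity check failed")
    payload = json.loads(base64.urlsafe_b64decode(body))
    if payload["sub"] != principal:
        raise ValueError("different principal")
    if now >= payload["exp"]:
        raise ValueError("expired")
    if payload["req"] != request_digest(method, arguments):
        raise ValueError("different request")
    return payload["state"]


token = seal({"step": 2}, "alice", "tools/call", {"name": "deploy"})
print(unseal(token, "alice", "tools/call", {"name": "deploy"}))  # {'step': 2}
```

HMAC provides integrity but not confidentiality, so the client can still read the payload; an AEAD construction would also hide it. The token remains reusable until it expires, so single-use semantics still need server-side enforcement.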