# Progress
Source: https://modelcontextprotocol.io/specification/2026-07-28/basic/patterns/progress

The Model Context Protocol (MCP) supports optional progress tracking for long-running
operations through notification messages. The server **MAY** send progress notifications
to report the status of requests the client has issued.

> [!NOTE]
>
> For brevity, the request example on this page shows only `progressToken` inside
> `_meta` and omits the other request metadata fields
> (`io.modelcontextprotocol/protocolVersion`, `io.modelcontextprotocol/clientInfo`,
> and `io.modelcontextprotocol/clientCapabilities`). Every request **MUST** include
> the required `_meta` fields; see
> [`_meta`](/specification/2026-07-28/basic/index#_meta).

## Progress Flow

When a client wants to *receive* progress updates for a request, it includes a
`progressToken` in the request metadata.

* A progress token **MUST** be a string or integer value.
* The client can choose progress tokens by any means, but each token **MUST** be unique
  across all active requests.

```json
{
  "jsonrpc": "2.0",
  "id": 1,
  "method": "some_method",
  "params": {
    "_meta": {
      "progressToken": "abc123"
    }
  }
}
```
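One way a client might satisfy the uniqueness rule is a counter that never repeats a
value. This is a minimal sketch, not an SDK API: the `with_progress_token` helper and
the `progress-N` token format are hypothetical.

```python
import itertools
from typing import Any

# Assumption: a process-wide counter is enough to keep tokens unique.
_token_counter = itertools.count(1)


def with_progress_token(request: dict[str, Any]) -> tuple[dict[str, Any], str]:
    """Hypothetical helper: return a copy of `request` carrying a fresh token."""
    token = f"progress-{next(_token_counter)}"  # hypothetical token format
    # Copy `params` and `_meta` so the caller's request is not mutated
    # and any existing `_meta` fields are preserved.
    params = dict(request.get("params") or {})
    meta = dict(params.get("_meta") or {})
    meta["progressToken"] = token
    params["_meta"] = meta
    return {**request, "params": params}, token


request = {"jsonrpc": "2.0", "id": 1, "method": "some_method"}
tagged, token = with_progress_token(request)
print(tagged["params"])  # {'_meta': {'progressToken': 'progress-1'}}
```

Never reusing a token is stricter than the rule requires, but it avoids having to check
which tokens are still active before issuing a new one.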

The server **MAY** then send progress notifications containing:

* The original progress token
* The current `progress` value
* An optional `total` value
* An optional `message` value

```json
{
  "jsonrpc": "2.0",
  "method": "notifications/progress",
  "params": {
    "progressToken": "abc123",
    "progress": 50,
    "total": 100,
    "message": "Reticulating splines..."
  }
}
```

* The `progress` value **MUST** increase with each notification, even if the total is
  unknown.
* The `progress` and `total` values **MAY** be floating point.
* The `message` field **SHOULD** provide relevant, human-readable progress information.
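These field rules can be sketched as a small builder that a server keeps per token. The
`ProgressBuilder` class is hypothetical, and it assumes "increase" means strictly
greater than the previous value.

```python
from typing import Any, Optional, Union


class ProgressBuilder:
    """Hypothetical helper that builds notifications for one progress token."""

    def __init__(self, token: Union[str, int]) -> None:
        self._token = token
        self._last: Optional[float] = None

    def build(
        self,
        progress: float,
        total: Optional[float] = None,
        message: Optional[str] = None,
    ) -> dict[str, Any]:
        # Assumption: a repeated value does not count as an increase.
        if self._last is not None and progress <= self._last:
            raise ValueError(f"progress must increase: {progress} <= {self._last}")
        self._last = progress

        params: dict[str, Any] = {"progressToken": self._token, "progress": progress}
        # Optional fields are left out entirely when not supplied.
        if total is not None:
            params["total"] = total
        if message is not None:
            params["message"] = message
        return {"jsonrpc": "2.0", "method": "notifications/progress", "params": params}


builder = ProgressBuilder("abc123")
first = builder.build(50, total=100, message="Reticulating splines...")
second = builder.build(50.5)  # floating point, total unknown
print(second["params"])  # {'progressToken': 'abc123', 'progress': 50.5}
```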

## Behavior Requirements

1. Progress notifications **MUST** only reference tokens that:
   * Were provided in an active request
   * Are associated with an in-progress operation

2. Servers receiving a request with a progress token **MAY**:
   * Choose not to send any progress notifications
   * Send notifications at whatever frequency they deem appropriate
   * Omit the total value if unknown
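Because a server can omit `total`, a client cannot always compute a percentage. A
minimal client-side sketch follows; the `ClientProgressTracker` class and its display
format are hypothetical, and silently dropping notifications for inactive tokens is an
assumption rather than a requirement stated here.

```python
from typing import Any, Optional, Union

ProgressToken = Union[str, int]


class ClientProgressTracker:
    """Hypothetical tracker for tokens the client has in flight."""

    def __init__(self) -> None:
        self._active: set[ProgressToken] = set()

    def start(self, token: ProgressToken) -> None:
        self._active.add(token)  # call when the request is sent

    def finish(self, token: ProgressToken) -> None:
        self._active.discard(token)  # call when the response arrives

    def describe(self, notification: dict[str, Any]) -> Optional[str]:
        params = notification["params"]
        # Assumption: notifications for inactive tokens are ignored.
        if params["progressToken"] not in self._active:
            return None
        total = params.get("total")
        if total:
            text = f"{params['progress'] / total:.0%}"
        else:
            # No usable total (missing or zero): show the raw value instead.
            text = f"{params['progress']} done"
        message = params.get("message")
        return f"{text}: {message}" if message else text


tracker = ClientProgressTracker()
tracker.start("abc123")
with_total = {"params": {"progressToken": "abc123", "progress": 50, "total": 100}}
without_total = {"params": {"progressToken": "abc123", "progress": 75}}
print(tracker.describe(with_total))     # 50%
print(tracker.describe(without_total))  # 75 done
```

The token is retired when the response arrives, not when `progress` reaches `total`,
since the server may send no notifications at all.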

```mermaid
sequenceDiagram
    participant Client
    participant Server

    Note over Client,Server: Request with progress token
    Client->>Server: Method request with progressToken

    Note over Client,Server: Progress updates
    Server-->>Client: Progress notification (0.2/1.0)
    Server-->>Client: Progress notification (0.6/1.0)
    Server-->>Client: Progress notification (1.0/1.0)

    Note over Client,Server: Operation complete
    Server->>Client: Method response
```
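The sequence in the diagram can be sketched from the server's side. Here
`handle_request`, the `send` callback, and the `result` placeholder are hypothetical
stand-ins for a real handler, transport, and method result.

```python
from typing import Any, Callable

Message = dict[str, Any]


def handle_request(request: Message, send: Callable[[Message], None]) -> None:
    """Hypothetical handler: report progress if asked, then respond."""
    meta = (request.get("params") or {}).get("_meta") or {}
    token = meta.get("progressToken")

    for progress in (0.2, 0.6, 1.0):  # placeholder checkpoints for real work
        # Compare with None: the integer 0 is a valid token but is falsy.
        if token is not None:
            send({
                "jsonrpc": "2.0",
                "method": "notifications/progress",
                "params": {"progressToken": token, "progress": progress, "total": 1.0},
            })

    # Placeholder result; nothing is sent for this token after the response.
    send({"jsonrpc": "2.0", "id": request["id"], "result": ...})


sent: list[Message] = []
handle_request(
    {
        "jsonrpc": "2.0",
        "id": 1,
        "method": "some_method",
        "params": {"_meta": {"progressToken": "abc123"}},
    },
    sent.append,  # assumption: a list stands in for the transport
)
print(len(sent))  # 4 (three notifications, then the response)
```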

## Implementation Notes

* Clients and servers **SHOULD** track active progress tokens
* Both parties **SHOULD** implement rate limiting to prevent flooding
* Progress notifications **MUST** stop once the operation completes
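On the server side, these notes might combine into one small sender. This is a sketch
using a minimum-interval throttle, which is only one possible form of rate limiting;
`ThrottledProgressSender`, the `send` and `clock` parameters, and the 0.5 second
interval are hypothetical. It assumes the caller passes increasing `progress` values.

```python
import time
from typing import Any, Callable, Optional, Union

ProgressToken = Union[str, int]


class ThrottledProgressSender:
    """Hypothetical sender that tracks tokens and throttles notifications."""

    def __init__(
        self,
        send: Callable[[dict[str, Any]], None],
        min_interval: float = 0.5,  # assumed value, in seconds
        clock: Callable[[], float] = time.monotonic,
    ) -> None:
        self._send = send
        self._min_interval = min_interval
        self._clock = clock
        # Active token -> time of its last notification (None if none sent yet).
        self._last_sent: dict[ProgressToken, Optional[float]] = {}

    def start(self, token: ProgressToken) -> None:
        self._last_sent[token] = None

    def report(self, token: ProgressToken, progress: float) -> bool:
        """Return True if a notification was sent."""
        if token not in self._last_sent:
            return False  # unknown or completed token
        now = self._clock()
        last = self._last_sent[token]
        if last is not None and now - last < self._min_interval:
            return False  # too soon after the previous notification
        self._last_sent[token] = now
        self._send({
            "jsonrpc": "2.0",
            "method": "notifications/progress",
            "params": {"progressToken": token, "progress": progress},
        })
        return True

    def complete(self, token: ProgressToken) -> None:
        self._last_sent.pop(token, None)


# A fake clock makes the example deterministic.
ticks = iter([0.0, 0.1, 0.6])
sent: list[dict[str, Any]] = []
sender = ThrottledProgressSender(sent.append, clock=lambda: next(ticks))
sender.start("abc123")
for value in (10, 20, 30):
    sender.report("abc123", value)
sender.complete("abc123")
sender.report("abc123", 40)  # dropped: the operation is complete
print([m["params"]["progress"] for m in sent])  # [10, 30]
```

Dropping intermediate updates does not break the ordering rule: any subset of an
increasing sequence, sent in order, is still increasing.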