# Subscriptions
Source: https://modelcontextprotocol.io/specification/2026-07-28/basic/patterns/subscriptions

`subscriptions/listen` opens a long-lived notification stream from the server to the
client. Unlike a one-off request, the stream stays open and delivers notifications until
the client cancels it, the server ends it, or the transport closes. It replaces the
former `resources/subscribe` RPC and the HTTP GET endpoint.

## Opening a Stream

The client sends a `subscriptions/listen` request with a `notifications` filter
specifying which event types it wants to receive. The server **MUST NOT** send
notification types the client has not explicitly requested.

```json theme={null}
{
  "jsonrpc": "2.0",
  "id": 1,
  "method": "subscriptions/listen",
  "params": {
    "_meta": {
      "io.modelcontextprotocol/protocolVersion": "2026-07-28",
      "io.modelcontextprotocol/clientInfo": {
        "name": "ExampleClient",
        "version": "1.0.0"
      },
      "io.modelcontextprotocol/clientCapabilities": {}
    },
    "notifications": {
      "toolsListChanged": true,
      "resourceSubscriptions": ["file:///project/config.json"]
    }
  }
}
```

### Notification Filter

| Field | Type | Description |
| - | - | - |
| `toolsListChanged` | `boolean` | Receive `notifications/tools/list_changed` when the tool list changes |
| `promptsListChanged` | `boolean` | Receive `notifications/prompts/list_changed` when the prompt list changes |
| `resourcesListChanged` | `boolean` | Receive `notifications/resources/list_changed` when the resource list changes |
| `resourceSubscriptions` | `string[]` | Receive `notifications/resources/updated` for these resource URIs |

All fields are optional. Omitting a field is equivalent to not subscribing to that
notification type.
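The following non-normative sketch shows one way a server could apply the filter before
sending an event notification. The helper `is_requested` is hypothetical, and exact
string matching of resource URIs is an assumption, since this page does not define URI
matching.

```python
from typing import Any

# Notification method -> boolean filter field, taken from the filter table.
LIST_CHANGED_FIELDS = {
    "notifications/tools/list_changed": "toolsListChanged",
    "notifications/prompts/list_changed": "promptsListChanged",
    "notifications/resources/list_changed": "resourcesListChanged",
}


def is_requested(
    notifications: dict[str, Any], method: str, params: dict[str, Any]
) -> bool:
    """Hypothetical helper: does the client's filter ask for this notification?"""
    if method in LIST_CHANGED_FIELDS:
        # An omitted field counts as "not subscribed".
        return notifications.get(LIST_CHANGED_FIELDS[method]) is True
    if method == "notifications/resources/updated":
        # Assumption: URIs are compared by exact string equality.
        return params.get("uri") in notifications.get("resourceSubscriptions", [])
    # Any other method was not requested, so it is not sent.
    return False


requested = {
    "toolsListChanged": True,
    "resourceSubscriptions": ["file:///project/config.json"],
}
print(is_requested(requested, "notifications/tools/list_changed", {}))  # True
print(is_requested(requested, "notifications/prompts/list_changed", {}))  # False
```

Returning `False` by default keeps unknown notification types off the stream. The check
covers event notifications only; the acknowledgment is sent regardless of the filter.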

## Acknowledgment

The server **MUST** send `notifications/subscriptions/acknowledged` as the first message
that carries the subscription's ID (in `_meta`, under
`io.modelcontextprotocol/subscriptionId`), and **MUST NOT** send any other notification
on the subscription before it. On stdio, where every subscription shares one channel,
this ordering is defined per subscription ID, not per channel: messages belonging to
other subscriptions **MAY** be interleaved before it.
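As a non-normative illustration of the per-ID rule, the sketch below scans an interleaved
stdio message sequence and reports the first message that arrives before its own
subscription's acknowledgment. The names `first_violation` and `note` are hypothetical,
and messages are assumed to be already parsed from JSON.

```python
from typing import Any, Optional

SUBSCRIPTION_ID = "io.modelcontextprotocol/subscriptionId"
ACK = "notifications/subscriptions/acknowledged"
TOOLS = "notifications/tools/list_changed"


def first_violation(messages: list[dict[str, Any]]) -> Optional[int]:
    """Hypothetical checker: index of the first out-of-order message, or None."""
    acknowledged = set()
    for index, message in enumerate(messages):
        # Notifications hold _meta in "params"; responses hold it in "result".
        body = message.get("params") or message.get("result") or {}
        sub_id = body.get("_meta", {}).get(SUBSCRIPTION_ID)
        if sub_id is None:
            continue  # Not part of any subscription.
        if message.get("method") == ACK:
            acknowledged.add(sub_id)
        elif sub_id not in acknowledged:
            return index
    return None


def note(method: str, sub_id: int) -> dict[str, Any]:
    """Hypothetical helper: a minimal notification tagged with a subscription ID."""
    meta = {SUBSCRIPTION_ID: sub_id}
    return {"jsonrpc": "2.0", "method": method, "params": {"_meta": meta}}


# Subscription 2 traffic ahead of subscription 1's acknowledgment is allowed.
print(first_violation([note(ACK, 2), note(TOOLS, 2), note(ACK, 1)]))  # None
# Subscription 1 traffic ahead of its own acknowledgment is not.
print(first_violation([note(ACK, 2), note(TOOLS, 1), note(ACK, 1)]))  # 1
```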

The `notifications` field in the acknowledgment reflects the subset of the requested
filter that the server agreed to honor. Notification types the server does not support
are omitted.

```json theme={null}
{
  "jsonrpc": "2.0",
  "method": "notifications/subscriptions/acknowledged",
  "params": {
    "_meta": {
      "io.modelcontextprotocol/subscriptionId": 1
    },
    "notifications": {
      "toolsListChanged": true,
      "resourceSubscriptions": ["file:///project/config.json"]
    }
  }
}
```
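A minimal, non-normative sketch of how a server might derive this acknowledgment from the
request. The function `acknowledge` and its `supported` parameter are hypothetical, and
it assumes support is decided per filter field rather than per resource URI.

```python
from typing import Any


def acknowledge(request: dict[str, Any], supported: set[str]) -> dict[str, Any]:
    """Hypothetical helper: build the acknowledgment for a listen request."""
    requested = request["params"].get("notifications", {})
    # Assumption: a field is honored whole or omitted whole.
    honored = {name: value for name, value in requested.items() if name in supported}
    return {
        "jsonrpc": "2.0",
        "method": "notifications/subscriptions/acknowledged",
        "params": {
            # The subscription ID is the JSON-RPC ID of the listen request.
            "_meta": {"io.modelcontextprotocol/subscriptionId": request["id"]},
            "notifications": honored,
        },
    }


# The request's own _meta is left out here because acknowledge() does not read it.
request = {
    "jsonrpc": "2.0",
    "id": 1,
    "method": "subscriptions/listen",
    "params": {
        "notifications": {"toolsListChanged": True, "promptsListChanged": True}
    },
}
ack = acknowledge(request, supported={"toolsListChanged", "resourceSubscriptions"})
print(ack["params"]["notifications"])  # {'toolsListChanged': True}
```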

The client **SHOULD** check the acknowledged filter against what it requested and handle
any unsupported types gracefully.
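One way to perform that check is to compute what was requested but not acknowledged. In
this non-normative sketch, `unhonored` is a hypothetical helper.

```python
from typing import Any


def unhonored(
    requested: dict[str, Any], acknowledged: dict[str, Any]
) -> dict[str, Any]:
    """Hypothetical helper: the part of the filter the server did not accept."""
    missing: dict[str, Any] = {}
    for name, value in requested.items():
        if value and not acknowledged.get(name):
            # A field was requested but is absent (or false) in the ack.
            missing[name] = value
    return missing


requested = {
    "toolsListChanged": True,
    "promptsListChanged": True,
    "resourceSubscriptions": ["file:///project/config.json"],
}
acknowledged = {
    "toolsListChanged": True,
    "resourceSubscriptions": ["file:///project/config.json"],
}
print(unhonored(requested, acknowledged))  # {'promptsListChanged': True}
```

What to do with the result is up to the client; it could, for example, log the gap or
stop expecting updates for those types.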

## Receiving Notifications

Every notification delivered on the stream carries
`io.modelcontextprotocol/subscriptionId` in `_meta`. Its value is the JSON-RPC ID of the
`subscriptions/listen` request that opened the stream. In the examples above, the
request used `"id": 1`, so the acknowledgment and all subsequent notifications carry the
subscription ID `1`. On stdio, where all messages share a single channel, clients
**MUST** use this field to correlate notifications with their originating subscription.

```json theme={null}
{
  "jsonrpc": "2.0",
  "method": "notifications/resources/updated",
  "params": {
    "_meta": {
      "io.modelcontextprotocol/subscriptionId": 1
    },
    "uri": "file:///project/config.json"
  }
}
```
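On the server side, routing every outgoing notification through one function makes the
field hard to forget. This is a non-normative sketch; `tag_notification` is a
hypothetical helper, and preserving any other `_meta` entries is an assumption.

```python
from typing import Any, Optional, Union

SUBSCRIPTION_ID = "io.modelcontextprotocol/subscriptionId"


def tag_notification(
    subscription_id: Union[int, str],
    method: str,
    params: Optional[dict[str, Any]] = None,
) -> dict[str, Any]:
    """Hypothetical helper: build a notification tagged with its subscription ID."""
    tagged = dict(params or {})  # Shallow copy, so the caller's dict is untouched.
    # Assumption: existing _meta entries are kept alongside the subscription ID.
    tagged["_meta"] = {**tagged.get("_meta", {}), SUBSCRIPTION_ID: subscription_id}
    return {"jsonrpc": "2.0", "method": method, "params": tagged}


message = tag_notification(
    1, "notifications/resources/updated", {"uri": "file:///project/config.json"}
)
print(message["params"]["_meta"])  # {'io.modelcontextprotocol/subscriptionId': 1}
```

The ID is passed through without conversion, so a numeric `1` and a string `"1"` remain
distinct values.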

## Multiple Concurrent Subscriptions

A client **MAY** have multiple subscriptions active at once: for example, one listening
for tool-list changes and another for resource updates. Each subscription is identified
by the JSON-RPC ID of its `subscriptions/listen` request, and every notification on the
stream carries that ID in `io.modelcontextprotocol/subscriptionId` so that clients can
demultiplex them.
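A minimal, non-normative sketch of client-side demultiplexing, using a table of handlers
keyed by subscription ID. The `SubscriptionRouter` class and its methods are
hypothetical, and reporting unknown IDs to the caller instead of raising an error is an
assumption.

```python
from typing import Any, Callable, Union

SUBSCRIPTION_ID = "io.modelcontextprotocol/subscriptionId"
Message = dict[str, Any]


class SubscriptionRouter:
    """Hypothetical router: one handler per active subscription."""

    def __init__(self) -> None:
        self._handlers: dict[Union[int, str], Callable[[Message], None]] = {}

    def register(
        self, request_id: Union[int, str], handler: Callable[[Message], None]
    ) -> None:
        self._handlers[request_id] = handler

    def dispatch(self, message: Message) -> bool:
        """Deliver a notification; return False if no subscription matches."""
        meta = message.get("params", {}).get("_meta", {})
        handler = self._handlers.get(meta.get(SUBSCRIPTION_ID))
        if handler is None:
            return False  # Assumption: the caller decides what to do with it.
        handler(message)
        return True


tool_events: list[Message] = []
resource_events: list[Message] = []
router = SubscriptionRouter()
router.register(1, tool_events.append)
router.register(2, resource_events.append)

router.dispatch(
    {
        "jsonrpc": "2.0",
        "method": "notifications/resources/updated",
        "params": {"_meta": {SUBSCRIPTION_ID: 2}, "uri": "file:///project/config.json"},
    }
)
print(len(tool_events), len(resource_events))  # 0 1
```

Registering the handler before sending `subscriptions/listen` avoids a window in which
the acknowledgment arrives with no handler in place.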

## Cancellation

A subscription ends when:

* The **client** cancels it by closing the SSE stream (HTTP) or by sending
  `notifications/cancelled` referencing the `subscriptions/listen` request ID (stdio).
* The **server** tears it down (e.g., during shutdown). It **SHOULD** send a
  successful `subscriptions/listen` response to signal a graceful end (see
  [Graceful Closure](#graceful-closure)), then close the stream.
* The underlying transport closes (HTTP timeout, TCP disconnect, stdio process
  exit).
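The client-initiated case differs by transport, as this non-normative sketch shows. The
function `cancel_subscription` and its `send` and `close_stream` callbacks are
hypothetical.

```python
from typing import Any, Callable, Union


def cancel_subscription(
    transport: str,
    request_id: Union[int, str],
    send: Callable[[dict[str, Any]], None],
    close_stream: Callable[[], None],
) -> None:
    """Hypothetical helper: end a subscription from the client side."""
    if transport == "http":
        # Closing the SSE stream is the cancellation signal.
        close_stream()
    elif transport == "stdio":
        # The channel is shared, so it stays open and a notification is sent.
        send(
            {
                "jsonrpc": "2.0",
                "method": "notifications/cancelled",
                "params": {"requestId": request_id},
            }
        )
    else:
        raise ValueError(f"unknown transport: {transport}")


sent: list[dict[str, Any]] = []
closed: list[bool] = []
cancel_subscription("stdio", 1, sent.append, lambda: closed.append(True))
print(len(sent), len(closed))  # 1 0
```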

### Graceful Closure

When the server ends a subscription on its own initiative (for example, during
shutdown), it **SHOULD** respond to the original `subscriptions/listen` request
with a completion result before closing the stream. The result carries no
method-specific data beyond the standard result fields and subscription
metadata. It is the JSON-RPC response to the long-lived request, correlated by
its `id`, and signals that the subscription ended gracefully. An abrupt
transport drop, by contrast, carries no response.

```json theme={null}
{
  "jsonrpc": "2.0",
  "id": 1,
  "result": {
    "resultType": "complete",
    "_meta": {
      "io.modelcontextprotocol/subscriptionId": 1
    }
  }
}
```

Like every other message on the stream, the response carries
`io.modelcontextprotocol/subscriptionId` in `_meta`, identifying which
subscription it closes. The value matches the JSON-RPC `id` of the originating
`subscriptions/listen` request.
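A non-normative sketch of a server shutdown path that responds to each active
subscription before closing its stream. The function `close_gracefully` and its `send`
and `close_stream` callbacks are hypothetical; `close_stream` is assumed to act on one
subscription and to leave a shared stdio channel open.

```python
from typing import Any, Callable, Iterable, Union

RequestId = Union[int, str]


def close_gracefully(
    active_ids: Iterable[RequestId],
    send: Callable[[dict[str, Any]], None],
    close_stream: Callable[[RequestId], None],
) -> None:
    """Hypothetical helper: complete, then close, every active subscription."""
    # Iterate over a copy in case close_stream mutates the caller's collection.
    for request_id in list(active_ids):
        send(
            {
                "jsonrpc": "2.0",
                "id": request_id,
                "result": {
                    "resultType": "complete",
                    # Same value as the response's "id".
                    "_meta": {"io.modelcontextprotocol/subscriptionId": request_id},
                },
            }
        )
        close_stream(request_id)  # Only after the response has been sent.


events: list[tuple[str, RequestId]] = []
close_gracefully(
    [1, 2],
    send=lambda message: events.append(("respond", message["id"])),
    close_stream=lambda request_id: events.append(("close", request_id)),
)
print(events)  # [('respond', 1), ('close', 1), ('respond', 2), ('close', 2)]
```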

A client that receives this response knows the subscription closed cleanly. If the
transport closes without this response, the disconnect was unexpected, and the
client **MAY** treat it as a trigger to reconnect.
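A client read loop can tell the two endings apart by whether the response arrived before
the messages ran out. In this non-normative sketch, `consume` and its return labels are
hypothetical, `messages` is assumed to hold only this subscription's traffic, and
treating a JSON-RPC error response as a third outcome is an assumption.

```python
from typing import Any, Callable, Iterable, Union


def consume(
    request_id: Union[int, str],
    messages: Iterable[dict[str, Any]],
    on_notification: Callable[[dict[str, Any]], None],
) -> str:
    """Hypothetical read loop: returns a label for how the subscription ended."""
    for message in messages:
        # A response has no "method" and echoes the ID of the listen request.
        if "method" not in message and message.get("id") == request_id:
            # Assumption: an error response is reported separately.
            return "graceful" if "result" in message else "error"
        on_notification(message)
    # The transport ended without a response: a candidate for reconnecting.
    return "disconnected"


meta = {"io.modelcontextprotocol/subscriptionId": 1}
changed = {
    "jsonrpc": "2.0",
    "method": "notifications/tools/list_changed",
    "params": {"_meta": meta},
}
done = {"jsonrpc": "2.0", "id": 1, "result": {"resultType": "complete", "_meta": meta}}

print(consume(1, [changed, done], lambda message: None))  # graceful
print(consume(1, [changed], lambda message: None))  # disconnected
```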

On **stdio**, if the connection is terminated and then re-established, the
client **MUST** re-send `subscriptions/listen` to restore its subscriptions,
because the server holds no subscription state across reconnections.
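The client therefore needs its own record of each filter. A minimal, non-normative
sketch follows; `SubscriptionRegistry` and the `send` callback are hypothetical, and
issuing fresh request IDs after a reconnect is an assumption.

```python
import itertools
from typing import Any, Callable

Send = Callable[[dict[str, Any]], None]


class SubscriptionRegistry:
    """Hypothetical client-side record of active subscription filters."""

    def __init__(self, meta: dict[str, Any]) -> None:
        self._meta = meta  # Protocol version, client info, and capabilities.
        self._ids = itertools.count(1)  # Stand-in for the client's ID allocator.
        self._active: dict[int, dict[str, Any]] = {}

    def listen(self, notifications: dict[str, Any], send: Send) -> int:
        """Send subscriptions/listen, remember the filter, and return the ID."""
        request_id = next(self._ids)
        self._active[request_id] = notifications
        send(
            {
                "jsonrpc": "2.0",
                "id": request_id,
                "method": "subscriptions/listen",
                "params": {"_meta": self._meta, "notifications": notifications},
            }
        )
        return request_id

    def resubscribe(self, send: Send) -> dict[int, int]:
        """Re-send every filter on a new connection; map old IDs to new IDs."""
        previous, self._active = self._active, {}
        # Assumption: each restored subscription gets a fresh request ID.
        return {old: self.listen(f, send) for old, f in previous.items()}


registry = SubscriptionRegistry(
    {
        "io.modelcontextprotocol/protocolVersion": "2026-07-28",
        "io.modelcontextprotocol/clientInfo": {
            "name": "ExampleClient",
            "version": "1.0.0",
        },
        "io.modelcontextprotocol/clientCapabilities": {},
    }
)
first_connection: list[dict[str, Any]] = []
registry.listen({"toolsListChanged": True}, first_connection.append)
registry.listen({"resourcesListChanged": True}, first_connection.append)

second_connection: list[dict[str, Any]] = []
id_map = registry.resubscribe(second_connection.append)
print(id_map)  # {1: 3, 2: 4}
```

The returned mapping lets the client move any per-subscription handlers to the new IDs.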

See [Cancellation][cancellation] for the full rules.

[cancellation]: /specification/2026-07-28/basic/patterns/cancellation